# Snowflake SQL API v2 — Endpoint Reference

Base URL: `https://${SNOWFLAKE_ACCOUNT}.snowflakecomputing.com`. Required headers on every request:

```
Authorization: Bearer ${SNOWFLAKE_TOKEN}
X-Snowflake-Authorization-Token-Type: KEYPAIR_JWT | OAUTH | PROGRAMMATIC_ACCESS_TOKEN   # optional — omit and Snowflake infers the type from the token
Content-Type: application/json
Accept: application/json
User-Agent: <name>/<version>              # required — requests without one are rejected
```
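
A minimal sketch of assembling these headers in Python. The helper name `sql_api_headers` and the
default `example-client/1.0` user agent are hypothetical; the header names and token types are the
ones listed above.

```python
TOKEN_TYPES = {"KEYPAIR_JWT", "OAUTH", "PROGRAMMATIC_ACCESS_TOKEN"}


# Hypothetical helper; "example-client/1.0" is a placeholder user agent.
def sql_api_headers(token, token_type=None, user_agent="example-client/1.0"):
    """Return the headers to send on every SQL API request."""
    headers = {
        "Authorization": f"Bearer {token}",
        "Content-Type": "application/json",
        "Accept": "application/json",
        "User-Agent": user_agent,
    }
    # The token-type header is optional, so add it only when the caller asks.
    if token_type is not None:
        if token_type not in TOKEN_TYPES:
            raise ValueError(f"unknown token type: {token_type}")
        headers["X-Snowflake-Authorization-Token-Type"] = token_type
    return headers
```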

Official docs: `https://docs.snowflake.com/en/developer-guide/sql-api/`.

## Table of contents

- [Endpoints](#endpoints)
- [Request body](#request-body-post-apiv2statements)
- [Response body](#response-body)
- [Result metadata & partitions](#result-metadata--partitions)
- [Bindings](#bindings)
- [Session parameters](#session-parameters)
- [Multi-statement requests](#multi-statement-requests)
- [Cross-cutting notes](#cross-cutting-notes)

---

## Endpoints

- **`POST /api/v2/statements`** — Submit a statement. Query params: `requestId` (UUID, for idempotency), `retry` (`true` to dedupe against a prior `requestId`), `async` (`true` to return `202` immediately), `nullable` (default `true` — SQL NULLs come back as JSON `null`; set `false` to get the string `"null"` instead). Body: see below.
- **`GET /api/v2/statements/{handle}`** — Poll status / fetch results. Query params: `partition` (0-indexed int; omit for 0), `requestId`. Returns `200` with data, `202` still running, `422` failed, `404` handle unknown or expired.
- **`POST /api/v2/statements/{handle}/cancel`** — Cancel. Best-effort; returns `200` whether or not cancellation took. Query param: `requestId`.

That's the whole surface. Catalog browsing, warehouse management, user management, etc. are all done
in SQL submitted via `POST /api/v2/statements`: `SHOW`, `DESCRIBE`, `INFORMATION_SCHEMA`, and
`ACCOUNT_USAGE` queries to read state, and DDL (`CREATE`, `ALTER`, `DROP`) to change it.
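
One way the three endpoints can fit together is a submit / poll / cancel loop. This is a sketch:
`http_json`, `run_statement`, and the `interval` / `max_polls` values are hypothetical, and it
assumes error responses carry a JSON body.

```python
import json
import time
import urllib.error
import urllib.request


# Hypothetical transport helper.
def http_json(method, url, headers, body=None):
    """Send one request and return (status, parsed JSON body)."""
    data = None if body is None else json.dumps(body).encode("utf-8")
    req = urllib.request.Request(url, data=data, headers=headers, method=method)
    try:
        with urllib.request.urlopen(req) as resp:
            return resp.status, json.load(resp)
    except urllib.error.HTTPError as err:
        # urllib raises on 4xx/5xx. Assumption: the error body is JSON or empty.
        return err.code, json.loads(err.read() or b"{}")


# Hypothetical helper; interval and max_polls are arbitrary illustrative defaults.
def run_statement(base_url, headers, body, send=http_json, interval=1.0, max_polls=60):
    """Submit a statement and poll until it leaves the 202 state."""
    status, payload = send("POST", f"{base_url}/api/v2/statements", headers, body)
    polls = 0
    while status == 202:
        url = f"{base_url}/api/v2/statements/{payload['statementHandle']}"
        if polls >= max_polls:
            send("POST", f"{url}/cancel", headers)  # best-effort cancel
            raise TimeoutError(f"still running after {polls} polls")
        time.sleep(interval)
        status, payload = send("GET", url, headers)
        polls += 1
    if status != 200:
        raise RuntimeError(f"HTTP {status}: {payload.get('message')}")
    return payload
```

Passing `send` as a parameter keeps the loop testable without an account.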

## Request body (POST /api/v2/statements)

```json
{
  "statement": "SELECT ...",
  "timeout": 45,
  "database": "MY_DB",
  "schema": "PUBLIC",
  "warehouse": "MY_WH",
  "role": "ANALYST",
  "bindings": { "1": {"type": "TEXT", "value": "abc"} },
  "parameters": { "TIMEZONE": "UTC", "QUERY_TAG": "sql-api", "MULTI_STATEMENT_COUNT": "1" },
  "resultSetMetaData": { "format": "jsonv2" }
}
```

- **`statement`** (string) — Required. One SQL statement, or `;`-separated with `MULTI_STATEMENT_COUNT`.
- **`timeout`** (int (seconds)) — Max statement *execution* time — a statement that exceeds it is cancelled (`408`). Default is the account's `STATEMENT_TIMEOUT_IN_SECONDS`; `0` = the maximum (604800 s). Independent of the fixed ~45 s window the POST blocks before falling back to `202`.
- **`database`, `schema`, `warehouse`, `role`** (string) — Session context. Fall back to the user's defaults. Case-sensitive only if the object was created with a quoted lowercase name.
- **`bindings`** (object) — 1-indexed string-keyed map of `{type, value}`. See Bindings below.
- **`parameters`** (object) — Session parameters (all values are strings). See Session parameters below.
- **`resultSetMetaData.format`** (string) — Ignored by the `/api/v2/` endpoints — the response always reports `"jsonv2"`. Don't bother setting it.
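
A small sketch of building this body so that unset fields are omitted and fall back to their
defaults. The `statement_body` helper is hypothetical; the field names come from the list above.

```python
OPTIONAL_FIELDS = {"timeout", "database", "schema", "warehouse", "role", "bindings", "parameters"}


# Hypothetical helper.
def statement_body(statement, **fields):
    """Build a POST /api/v2/statements body, leaving out fields set to None."""
    unknown = set(fields) - OPTIONAL_FIELDS
    if unknown:
        raise ValueError(f"unknown fields: {sorted(unknown)}")
    body = {"statement": statement}
    # Compare with None, not truthiness: timeout=0 is meaningful (the maximum).
    body.update({key: value for key, value in fields.items() if value is not None})
    return body


body = statement_body("SELECT 1", timeout=0, warehouse="MY_WH", role=None)
```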

## Response body

On `200` (or `202`):

```json
{
  "resultSetMetaData": {
    "numRows": 1234,
    "format": "jsonv2",
    "rowType": [
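      {"name": "COL_A", "type": "fixed", "scale": 0, "precision": 38, "nullable": true, "length": null},
      {"name": "COL_B", "type": "text", "scale": null, "precision": null, "nullable": true, "length": 16777216}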
    ],
    "partitionInfo": [
      {"rowCount": 1000, "uncompressedSize": 524288},
      {"rowCount": 234,  "uncompressedSize": 122880}
    ]
  },
  "data": [ ["1", "foo"], ["2", "bar"] ],
  "code": "090001",
  "statementStatusUrl": "/api/v2/statements/01b2...?requestId=...",
  "requestId": "...",
  "sqlState": "00000",
  "statementHandle": "01b2abcd-0000-1234-0000-00000abc1234",
  "message": "Statement executed successfully.",
  "createdOn": 1716000000000
}
```

On `422` (failure) the same envelope appears but `data` is absent, `code`/`sqlState`/`message` carry
the error, and `resultSetMetaData` may be absent.

On `202` the body has `code: "333334"`, `statementStatusUrl`, `statementHandle`, and a `message`
like "Asynchronous execution in progress."
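
Because `data` rows are positional arrays, column names have to be joined in from `rowType`. A
sketch of handling the three response shapes, with a hypothetical `rows_as_dicts` helper that
assumes column names are unique:

```python
# Hypothetical helper. Assumption: column names are unique (duplicates would overwrite).
def rows_as_dicts(status, payload):
    """Return inline rows as dicts, or None while the statement is still running."""
    if status == 202:
        return None  # no data yet; poll statementStatusUrl
    if status != 200:
        # Failure bodies have no data, and resultSetMetaData may be missing.
        raise RuntimeError(
            f"{payload.get('code')} ({payload.get('sqlState')}): {payload.get('message')}"
        )
    names = [col["name"] for col in payload["resultSetMetaData"]["rowType"]]
    return [dict(zip(names, row)) for row in payload["data"]]
```

This covers only the rows returned inline, and cell values stay as undecoded strings.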

## Result metadata & partitions

`rowType[]` entries describe each column. `type` is one of:

`fixed` (DECIMAL/NUMBER/INT), `real` (FLOAT/DOUBLE), `text` (VARCHAR/STRING), `binary`, `boolean`,
`date`, `time`, `timestamp_ltz`, `timestamp_ntz`, `timestamp_tz`, `variant`, `object`, `array`,
`geography`, `geometry`, `vector`.

Non-NULL `data[]` cells are **always JSON strings** regardless of `type`, with these default encodings:

- `fixed`/`real`: numeric string (`"42"`, `"3.14"`).
- `binary`: hex string.
- `boolean`: `"true"` / `"false"`.
- `date`: integer days since epoch as a string (`"18262"`).
- `time` / `timestamp_ltz` / `timestamp_ntz`: seconds since epoch (or midnight, for `time`) with 9
  decimal places (`"82919.000000000"`).
- `timestamp_tz`: same, followed by a space and an encoded timezone offset — subtract 1440 to get
  the offset in minutes (`"1616173619.000000000 1500"` → offset 60, i.e. `+0100`).
- `variant`/`object`/`array`: a JSON string you can parse with another `jq` pass.
- NULL: `null` (or the string `"null"` if you set `nullable=false`).
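
The encodings above can be sketched as a decoder. `decode_cell` is a hypothetical name; it assumes
`nullable` was left at `true`, binary output is hex, and the seconds in `timestamp_ltz` /
`timestamp_tz` denote a UTC instant. Python's `datetime` stops at microseconds, so nanoseconds are
truncated.

```python
import json
from datetime import date, datetime, timedelta, timezone
from decimal import Decimal

EPOCH = datetime(1970, 1, 1, tzinfo=timezone.utc)


def _seconds(text):
    # Decimal avoids float rounding; digits past microseconds are dropped.
    return timedelta(microseconds=int(Decimal(text) * 1_000_000))


# Hypothetical helper.
def decode_cell(value, col_type):
    """Convert one data[] cell to a Python value using its rowType type."""
    if value is None:
        return None
    if col_type == "fixed":
        return Decimal(value)
    if col_type == "real":
        return float(value)
    if col_type == "binary":
        return bytes.fromhex(value)  # assumes HEX output format
    if col_type == "boolean":
        return value == "true"
    if col_type == "date":
        return date(1970, 1, 1) + timedelta(days=int(value))
    if col_type == "time":
        return (datetime.min + _seconds(value)).time()
    if col_type == "timestamp_ntz":
        return (EPOCH + _seconds(value)).replace(tzinfo=None)
    if col_type == "timestamp_ltz":
        return EPOCH + _seconds(value)  # assumed UTC instant, returned in UTC
    if col_type == "timestamp_tz":
        seconds, encoded = value.split(" ")
        offset = timezone(timedelta(minutes=int(encoded) - 1440))
        return (EPOCH + _seconds(seconds)).astimezone(offset)
    if col_type in ("variant", "object", "array"):
        return json.loads(value)
    return value  # text and any type not handled above


print(decode_cell("18262", "date"))  # 2020-01-01
print(decode_cell("82919.000000000", "time"))  # 23:01:59
```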

`partitionInfo[]` has one entry per result partition. Partition 0 is returned inline with the `200`;
fetch the rest via `?partition=N`. Partition responses after the first are gzip-compressed
(`Content-Encoding: gzip`) and contain only `data` — no metadata. Partitions are immutable and
independently fetchable for 24 hours.
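
A sketch of reading every row across partitions. `http_get_raw` and `iter_rows` are hypothetical
helpers. `urllib` does not decompress responses on its own, so the code checks `Content-Encoding`.

```python
import gzip
import json
import urllib.request


# Hypothetical transport helper.
def http_get_raw(url, headers):
    """Return (Content-Encoding header, raw body bytes)."""
    req = urllib.request.Request(url, headers=headers)
    with urllib.request.urlopen(req) as resp:
        return resp.headers.get("Content-Encoding"), resp.read()


# Hypothetical helper; `first` is the parsed 200 response.
def iter_rows(base_url, headers, first, get=http_get_raw):
    """Yield rows from partition 0 (inline), then from each remaining partition."""
    yield from first["data"]
    handle = first["statementHandle"]
    count = len(first["resultSetMetaData"]["partitionInfo"])
    for n in range(1, count):
        url = f"{base_url}/api/v2/statements/{handle}?partition={n}"
        encoding, raw = get(url, headers)
        if encoding == "gzip":
            raw = gzip.decompress(raw)
        yield from json.loads(raw)["data"]
```

The generator holds one fetched partition at a time. With `curl`, `--compressed` handles the gzip step.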

## Bindings

1-indexed, string-keyed object. Values are always strings; `type` tells Snowflake how to coerce
them. Positional placeholders in the SQL are `?` — the bindings keys `"1"`, `"2"`, … map to the
first, second, … `?` in order. Named and `:1`-style numeric placeholders are not supported in the
SQL API, and bindings are not supported in multi-statement requests.

- **`FIXED`** (INTEGER/NUMBER) — decimal string
- **`REAL`** (FLOAT) — decimal string
- **`TEXT`** (VARCHAR) — raw string
- **`BINARY`** (BINARY) — hex-encoded string
- **`BOOLEAN`** (BOOLEAN) — `"true"` / `"false"`
- **`DATE`** (DATE) — milliseconds since epoch, as a string
- **`TIME`** / **`TIMESTAMP_LTZ`** / **`TIMESTAMP_NTZ`** — nanoseconds since epoch, as a string
- **`TIMESTAMP_TZ`** — `"<nanoseconds-since-epoch> <offset-minutes>"`

To bind a human-readable date/time literal, use type `TEXT` and let Snowflake auto-detect the
format.

Array bindings (`INSERT ... VALUES (?)` batched) set `"value"` to a JSON array of strings.
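
A sketch of mapping Python values onto these binding types. `to_binding` and `make_bindings` are
hypothetical, and the choice of `TIMESTAMP_NTZ` for naive datetimes and `TIMESTAMP_LTZ` for aware
ones is an assumption. `TIME`, `TIMESTAMP_TZ`, and array bindings are left out.

```python
from datetime import date, datetime, timedelta, timezone


# Hypothetical helper.
def to_binding(value):
    """Return a {type, value} binding with the value encoded as a string."""
    if isinstance(value, bool):  # check before int: bool is a subclass of int
        return {"type": "BOOLEAN", "value": "true" if value else "false"}
    if isinstance(value, int):
        return {"type": "FIXED", "value": str(value)}
    if isinstance(value, float):
        return {"type": "REAL", "value": repr(value)}
    if isinstance(value, bytes):
        return {"type": "BINARY", "value": value.hex()}
    if isinstance(value, datetime):  # check before date: datetime subclasses date
        # Assumption: naive -> TIMESTAMP_NTZ, aware -> TIMESTAMP_LTZ.
        aware = value.tzinfo is not None
        epoch = datetime(1970, 1, 1, tzinfo=timezone.utc if aware else None)
        nanos = (value - epoch) // timedelta(microseconds=1) * 1000
        return {"type": "TIMESTAMP_LTZ" if aware else "TIMESTAMP_NTZ", "value": str(nanos)}
    if isinstance(value, date):
        millis = (value - date(1970, 1, 1)).days * 86_400_000
        return {"type": "DATE", "value": str(millis)}
    if isinstance(value, str):
        return {"type": "TEXT", "value": value}
    raise TypeError(f"no binding for {type(value).__name__}")


def make_bindings(*values):
    """Key bindings "1", "2", ... in the order of the ? placeholders."""
    return {str(i): to_binding(v) for i, v in enumerate(values, start=1)}


bindings = make_bindings(42, "abc", date(2020, 1, 1))
```

Note the asymmetry: a bound `DATE` is milliseconds since epoch, while a returned `date` cell is days.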

## Session parameters

Passed as string values in the `parameters` object. Commonly useful ones:

- **`MULTI_STATEMENT_COUNT`** (`"1"`) — Number of statements in the request. `"0"` = any.
- **`QUERY_TAG`** (`""`) — Free text attached to the query for auditing (`QUERY_HISTORY.QUERY_TAG`).
- **`TIMEZONE`** (account default) — Session timezone for `TIMESTAMP_LTZ` / `CURRENT_TIMESTAMP`.
- **`STATEMENT_TIMEOUT_IN_SECONDS`** (account default) — Server-side hard cap on statement runtime.
- **`BINARY_OUTPUT_FORMAT`** (`HEX`) — `HEX` or `BASE64` for binary columns.
- **`DATE_OUTPUT_FORMAT` / `TIME_OUTPUT_FORMAT` / `TIMESTAMP_*_OUTPUT_FORMAT`** (account default) — Only affects cast-to-string, not the raw `data[]` encoding.
- **`USE_CACHED_RESULT`** (`"true"`) — Set `"false"` to bypass the result cache.
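
Since every value must be a string, it can help to normalize them in one place. A minimal sketch,
where `session_parameters` and the `nightly-report` tag are hypothetical:

```python
# Hypothetical helper.
def session_parameters(**params):
    """Return a parameters object with uppercase keys and string values."""
    out = {}
    for name, value in params.items():
        if isinstance(value, bool):
            value = "true" if value else "false"  # str(False) would give "False"
        out[name.upper()] = str(value)
    return out


# "nightly-report" is a placeholder tag.
params = session_parameters(
    query_tag="nightly-report", multi_statement_count=1, use_cached_result=False
)
```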

## Multi-statement requests

Set `MULTI_STATEMENT_COUNT` to the count (or `"0"` for any). The `200`/`202` returns a **parent**
`statementHandle` plus a `statementHandles[]` array of child handles. Poll / fetch each child
separately. The parent handle's `GET` returns per-child status but no data.

```json
{
  "statementHandle": "01b2...",
  "statementHandles": ["01b2-child1", "01b2-child2"]
}
```

DDL + DML + SELECT can be mixed. Temp tables created in statement 1 are visible in statement 2.
`BEGIN` / `COMMIT` / `ROLLBACK`, `USE`, `ALTER SESSION`, session-variable assignment, and temporary
table/stage creation are *only* supported inside a multi-statement request.
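
A sketch of building a multi-statement body and locating each child's results. The helpers and the
`scratch` table are hypothetical, and it assumes each list item holds exactly one statement.

```python
# Hypothetical helper. Assumption: one statement per list item.
def multi_statement_body(statements):
    """Join statements with ';' and set MULTI_STATEMENT_COUNT to match."""
    cleaned = [s.strip().rstrip(";") for s in statements]
    return {
        "statement": "; ".join(cleaned),
        "parameters": {"MULTI_STATEMENT_COUNT": str(len(cleaned))},
    }


# Hypothetical helper.
def child_urls(base_url, parent):
    """Return one GET URL per child statement in the parent response."""
    return [f"{base_url}/api/v2/statements/{h}" for h in parent["statementHandles"]]


# "scratch" is a placeholder table; it is visible to the later statements.
body = multi_statement_body([
    "CREATE TEMPORARY TABLE scratch (n INT)",
    "INSERT INTO scratch VALUES (1), (2);",
    "SELECT SUM(n) FROM scratch",
])
```

Deriving the count from the list keeps it in step with the SQL when statements are added or removed.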

## Cross-cutting notes

**Statement handle lifetime.** Results are retained for 24 hours. After that, `GET` returns `404`
and the only way to reproduce the result is to re-run the SQL.

**Idempotency.** POSTs are not idempotent by default. Use `requestId` on the first attempt and
`requestId` + `retry=true` on retries — Snowflake dedupes against the request ID for 24 hours.
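
A sketch of that pattern: one UUID per logical statement, reused across attempts. `post_with_retry`,
its `send` callable, and the backoff values are hypothetical; `send` is assumed to return HTTP error
statuses and raise `OSError` only for network failures.

```python
import time
import uuid
from urllib.parse import urlencode


# Hypothetical helper. Assumption: send(method, url, headers, body) raises
# OSError only when the network call itself fails.
def post_with_retry(base_url, headers, body, send, attempts=3, backoff=1.0):
    """POST a statement, retrying network failures under the same requestId."""
    request_id = str(uuid.uuid4())  # generated once, outside the loop
    for attempt in range(attempts):
        query = {"requestId": request_id}
        if attempt > 0:
            query["retry"] = "true"  # ask Snowflake to dedupe on requestId
        url = f"{base_url}/api/v2/statements?{urlencode(query)}"
        try:
            return send("POST", url, headers, body)
        except OSError:
            if attempt == attempts - 1:
                raise
            time.sleep(backoff * 2 ** attempt)  # exponential backoff
```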

**Case sensitivity.** Unquoted identifiers are uppercased. `"my_table"` (quoted, lowercase) is a
different object from `my_table` / `MY_TABLE`. If a table "doesn't exist," check quoting first.
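
A rough model of that rule for a single identifier, using a hypothetical `resolve_identifier` and
assuming `QUOTED_IDENTIFIERS_IGNORE_CASE` is left at its default of `FALSE`:

```python
# Hypothetical helper. Assumes QUOTED_IDENTIFIERS_IGNORE_CASE = FALSE.
def resolve_identifier(text):
    """Return the stored name that an identifier written in SQL refers to."""
    if len(text) >= 2 and text.startswith('"') and text.endswith('"'):
        # Quoted: case is preserved, and a doubled quote escapes one quote.
        return text[1:-1].replace('""', '"')
    return text.upper()  # unquoted: folded to uppercase


print(resolve_identifier("my_table"))  # MY_TABLE
print(resolve_identifier('"my_table"'))  # my_table
```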

**Warehouse billing.** Per-second while a warehouse is running, with a 60-second minimum each time
the warehouse starts or resumes (auto-resume from suspended counts). Queries on an already-running
warehouse do not each incur a 60-second minimum. A suspended warehouse auto-resumes on the first
query and auto-suspends after idle. Prefer `XSMALL` for metadata / small scans.
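
The minimum applies per resume, not per query. A simplified sketch for a single-cluster warehouse
that is never resized, with a hypothetical `billed_seconds` helper and made-up durations:

```python
# Hypothetical helper; ignores resizing and multi-cluster warehouses.
def billed_seconds(run_durations):
    """Sum billed time, where each item is seconds from resume to suspend."""
    return sum(max(60, seconds) for seconds in run_durations)


print(billed_seconds([10, 10, 10]))  # 180: three resumes, each billed the minimum
print(billed_seconds([30]))  # 60: same total runtime in a single resume
```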

**`422` ≠ "bad request."** Snowflake uses `422 Unprocessable Entity` for *SQL-level* failures
(syntax error, object not found, permission denied on a table): the HTTP request was well-formed,
but the statement failed. Read `message` and `sqlState` instead of retrying blindly.
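
One possible dispatch on status code. `next_action` is hypothetical. `429` means rate limited (back
off per `Retry-After`), and `503` / `504` are transient (retry with backoff).

```python
# Hypothetical helper.
def next_action(status):
    """Decide what a client should do after a SQL API response."""
    if status == 200:
        return "read"
    if status == 202:
        return "poll"
    if status in (429, 503, 504):
        return "retry"  # 429: back off per Retry-After; 503/504: retry with backoff
    # 422 (SQL failed), 408 (statement timed out), 404 (handle gone), and any
    # other status: don't resend the same request blindly, report the error.
    return "fail"
```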

**Result cache.** Identical queries from the same role hit the result cache for free (no warehouse
time). `USE_CACHED_RESULT=false` disables this when you need fresh data.

**Unsupported statements.** `PUT` and `GET` (stage file transfer) do not work through the SQL API —
use a driver for those. Some stored procedures that return Arrow-format result sets also fail.
